# examples

Four vertical demos, each running both agents (shopping and merchant) over one catalog:
`retail/` (ACME), `travel/` (ACME Travel), `telecom/` (ACME Mobile), and `entertainment/`
(ACME Tickets). `python scripts/run_demo.py <vertical>` starts one; each vertical's README
lists its ports, prompts to try in the storefront and the merchant app, and what it adds to
the libraries.

## Layout

| Path | Contents |
|---|---|
| `demo_common/` | Host code the four APIs share: app and middleware (`host.py`), session store (`sessions.py`), storefront routes (`storefront.py`), merchant router (`merchant.py`), memory routes and fixture seeder (`memory.py`), mock-backend helpers (`*_fixtures.py`) |
| `web-shared/` | The npm package the eight web apps import: the API client, the session and turn hooks, the event types (`protocol.ts` mirrors `commerce_common/streaming.py`), the transcript and inspector components, shared primitives and icons, and the two app frames (`storefront/`, `portal/`) |
| `package.json` | The npm workspace: `web-shared` plus every `*/storefront-web` and `*/merchant-web` (`npm ci` installs all of them) |
| `<vertical>/api/` | One FastAPI process: the two mock backends, the two agent configs (`agent_config.py`), the vertical's own routes and presentation extensions, and the merchant router mounted under `/api/merchant` |
| `<vertical>/data/` | The fixtures both backends load, listed in the vertical's README |
| `<vertical>/storefront-web/`, `<vertical>/merchant-web/` | The Next.js apps: this vertical's cards, views, and tokens over `web-shared` |

`demo_common` keeps sessions, carts, and staged changes in the memory of a single process.
A second worker would not see that state, so the examples run one worker.
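
A minimal sketch of why the worker count matters, using a plain in-process dictionary as the
example's store. `ToyStore` and its methods are hypothetical stand-ins, not the API of
`sessions.py`, and the two instances play the part of two worker processes.

```python
import secrets
from typing import Optional


class ToyStore:
    """Hypothetical in-memory store; not the real demo_common/sessions.py."""

    def __init__(self) -> None:
        self._sessions = {}  # session id -> state, private to this instance

    def create(self) -> str:
        session_id = secrets.token_urlsafe(16)
        self._sessions[session_id] = {"cart": []}  # sample data
        return session_id

    def get(self, session_id: str) -> Optional[dict]:
        return self._sessions.get(session_id)


# Each worker process would build its own store, modeled here as two instances.
worker_a, worker_b = ToyStore(), ToyStore()
sid = worker_a.create()

print(worker_a.get(sid))  # {'cart': []}
print(worker_b.get(sid))  # None
```

A request routed to the other worker would find no session, so running several workers
would need a store they all share.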

`web-shared` holds the session, streaming, and rendering plumbing in one place. Each app holds
its own components: `components/generative/` has one entry per presentation tool, typed by
the app's `lib/types.ts`. The four verticals' frontends are therefore four builds of the same
payload schemas (`shopping_agent/tools/presentation.py`,
`merchant_agent/tools/presentation.py`); a deployment's frontend is a fifth.
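
A rough sketch of that arrangement, with string formatting standing in for the apps'
components: one payload schema, and one table per app keyed by tool name. The tool name
`show_item`, the `ItemPayload` fields, and `render` are all hypothetical and do not come
from the presentation modules.

```python
from typing import Callable, Mapping, TypedDict


class ItemPayload(TypedDict):
    """Hypothetical payload schema shared by every app."""

    name: str
    price_cents: int


Registry = Mapping[str, Callable[[ItemPayload], str]]

# One entry per presentation tool; "show_item" is a hypothetical tool name.
retail: Registry = {
    "show_item": lambda p: f"{p['name']}: ${p['price_cents'] / 100:.2f}",
}
travel: Registry = {
    "show_item": lambda p: f"{p['name']}, from ${p['price_cents'] // 100}",
}


def render(registry: Registry, tool: str, payload: ItemPayload) -> str:
    """Look up the app's component for this tool; raises KeyError if it has none."""
    return registry[tool](payload)


item: ItemPayload = {"name": "Sample", "price_cents": 1250}
print(render(retail, "show_item", item))  # Sample: $12.50
print(render(travel, "show_item", item))  # Sample, from $12
```

Under this model, a new frontend supplies a new table and leaves the schema alone.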

## Showcase pages

Every web app serves `/showcase`, which renders each of its components from
`lib/showcase-fixtures.ts`. The page needs neither the API nor a key, and `run_demo.py`
prints the storefront's showcase URL once the demo is up. Open the page when changing a
component.

## Identity

A storefront session starts by naming a profile from `data/users.json` (`POST /api/session`);
a merchant session binds to the one merchant the process serves. Every later request carries
only the session id, in the `X-Session-Id` header, and the routes resolve the principal from it.

## Environment variables

| Variable | Effect | Read in | Default |
|---|---|---|---|
| `ANTHROPIC_API_KEY` or `ANTHROPIC_AUTH_TOKEN` | Chat credentials; the environment wins over `<vertical>/.env`, which wins over the repo-root `.env` | `demo_common/host.py` | unset (client credential chain) |
| `COMMERCE_DEMO_AUTH` | `sdk` skips the `.env` files and clears the key variables so the client's credential chain is used; `run_demo.py --federated` sets it | `demo_common/host.py` | unset |
| `DEMO_ALLOWED_HOSTS` | Comma-separated Host values the API answers to besides `localhost` and `127.0.0.1` | `demo_common/host.py` | unset |
| `DEMO_LOG_LEVEL` | `INFO` writes one line per model call; `DEBUG` adds each request and response | `demo_common/host.py` | `INFO` |
| `MERCHANT_REQUIRE_HOST_APPROVAL` | `0` lets an approval typed in chat apply a change; `1` requires the preview card's button | `demo_common/host.py` | `1` |
| `MERCHANT_ANALYSIS_CODE_EXECUTION` | `1` mounts the hosted code execution tool in the retail analysis delegate | `retail/api/agent_config.py` | `0` |
| `MERCHANT_ANALYSIS_MODEL` | The retail analysis delegate's model | `retail/api/agent_config.py` | unset (main model) |
| `NEXT_PUBLIC_API_URL` | Where a web app sends its requests; `run_demo.py` sets it to the port the API came up on | `<app>/lib/api.ts` | `http://localhost:<API_PORT>` |

The API reads its variables at startup; a web app takes the `NEXT_PUBLIC_` values when it
is built or its dev server starts. A changed value therefore needs a restart or a rebuild.
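
A minimal sketch of the credential and host rules in the table, with the `.env` files passed
in as dictionaries and `ANTHROPIC_API_KEY` as the credential. The function names
are hypothetical rather than those in `demo_common/host.py`, and the empty result models `sdk`
mode clearing the key variables.

```python
from collections import ChainMap

KEY_VAR = "ANTHROPIC_API_KEY"


def resolve_credentials(environ: dict, vertical_env: dict, root_env: dict) -> dict:
    """Hypothetical helper: return the key variable the API would start with."""
    if environ.get("COMMERCE_DEMO_AUTH") == "sdk":
        return {}  # no keys and no .env files: the client's credential chain applies
    # ChainMap returns the first match: environment, <vertical>/.env, repo-root .env.
    merged = ChainMap(environ, vertical_env, root_env)
    return {KEY_VAR: merged[KEY_VAR]} if KEY_VAR in merged else {}


def allowed_hosts(environ: dict) -> list:
    """Hypothetical helper: the two defaults plus DEMO_ALLOWED_HOSTS."""
    extra = environ.get("DEMO_ALLOWED_HOSTS", "").split(",")
    return ["localhost", "127.0.0.1"] + [host for host in extra if host]


# Placeholder values, not real keys.
vertical_env = {"ANTHROPIC_API_KEY": "from-vertical"}
root_env = {"ANTHROPIC_API_KEY": "from-root"}

print(resolve_credentials({}, vertical_env, root_env))
# {'ANTHROPIC_API_KEY': 'from-vertical'}
print(allowed_hosts({"DEMO_ALLOWED_HOSTS": "demo.example"}))
# ['localhost', '127.0.0.1', 'demo.example']
```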
